# Claude Code config: long-running primitives

Example implementations of the long-running primitives as native Claude Code hooks. Copy `.claude/` into your project as a starting point, then adapt the file paths and matching rules to your project's layout.

**Requires:** `bash`, `git`, `python3` (the hooks parse JSON via python3; without it they silently no-op).

```bash
cp -r .claude/ /path/to/your/project/
chmod +x /path/to/your/project/.claude/hooks/*.sh
cd /path/to/your/project && claude
```
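
Since a missing `python3` disables the hooks without any error, it can be worth checking the requirements before the first session. A minimal sketch; `check_deps` is a hypothetical helper, not part of this config:

```bash
# Hypothetical helper: print each tool that is not on PATH, return 1 if any is missing
check_deps() {
  local missing=0 tool
  for tool in "$@"; do
    if ! command -v "$tool" >/dev/null 2>&1; then
      echo "missing: $tool"
      missing=1
    fi
  done
  return "$missing"
}

check_deps bash git python3 || echo "install the missing tools before relying on the hooks" >&2
```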

| File | Primitive |
|---|---|
| `.claude/hooks/kill-switch.sh` | Halt every tool call while `./AGENT_STOP` exists |
| `.claude/hooks/steer.sh` | Surface `./STEER.md` content to the agent once, then clear it |
| `.claude/hooks/track-read.sh` + `.claude/hooks/verify-gate.sh` | Deny marking a test as passing until the agent has opened evidence (a screenshot or console log) with the Read tool |
| `.claude/hooks/commit-on-stop.sh` | Commit at the end of every session |
| `.claude/CLAUDE.md` | Progress-file convention, one-feature-at-a-time, proof-before-passing |
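
The kill switch and steering primitives both reduce to a file check. A minimal sketch of that logic, not the contents of the shipped scripts: the function names are hypothetical, status 2 stands in for "block this tool call", and "clear" is assumed to mean truncating `STEER.md` rather than deleting it.

```bash
# Hypothetical: return 2 (assumed "block" status) while AGENT_STOP exists in directory $1
kill_switch() {
  if [ -e "$1/AGENT_STOP" ]; then
    echo "AGENT_STOP present; halting." >&2
    return 2
  fi
}

# Hypothetical: print STEER.md once, then truncate it (assumed meaning of "clear")
steer_once() {
  local file="$1/STEER.md"
  [ -s "$file" ] || return 0   # missing or empty: nothing to surface
  cat "$file"
  : > "$file"
}

# Demo in a scratch directory
demo=$(mktemp -d)
echo "Prioritize feature-2 next." > "$demo/STEER.md"
steer_once "$demo"   # prints the message
steer_once "$demo"   # prints nothing, the file is now empty

touch "$demo/AGENT_STOP"
kill_switch "$demo" || echo "blocked with status $?"
```

From the operator's side, `touch AGENT_STOP` halts the agent, `rm AGENT_STOP` lets tool calls through again, and writing to `STEER.md` queues a one-time message.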

The verify gate guards a results file you create in your project (default name `test-results.json`; override with `RESULTS_FILE`). Shape it however you like; the hook only cares that the file exists and that the agent opened evidence before touching it. A minimal starting point:

```json
{ "feature-1": { "passes": false }, "feature-2": { "passes": false } }
```
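
One way to picture how the two hooks cooperate: reading evidence adds a line to `.claude/.evidence-reads`, and a write to the results file resets it to 0 lines. This is a sketch, not the shipped implementation. The function names and return statuses are the sketch's own, only `.png` screenshots are matched here (the real patterns are in `track-read.sh`), and the JSON parsing the real hooks do is left out.

```bash
# Scratch paths for the demo
work=$(mktemp -d)
mkdir -p "$work/.claude"
RESULTS_FILE="$work/test-results.json"
EVIDENCE_READS="$work/.claude/.evidence-reads"

# Add a line when the path being read is a screenshot
track_read() {
  case "$1" in
    *.png) echo "$1" >> "$EVIDENCE_READS" ;;
  esac
}

# Allow (0) or deny (1) a write to path $1
verify_gate() {
  [ "$1" = "$RESULTS_FILE" ] || return 0   # other files are not guarded
  if [ -s "$EVIDENCE_READS" ]; then
    : > "$EVIDENCE_READS"                  # reset to 0 on this write
    return 0
  fi
  echo "Read evidence before editing $RESULTS_FILE" >&2
  return 1
}

echo '{ "feature-1": { "passes": false } }' > "$RESULTS_FILE"
verify_gate "$RESULTS_FILE" || echo "denied"   # no evidence read yet
track_read shots/feature-1.png
verify_gate "$RESULTS_FILE" && echo "allowed"  # one read recorded, now reset to 0
```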

The gate tracks evidence per session, not per test: opening any screenshot unlocks one write to the results file, whichever test that screenshot shows. For per-test tracking, extend `track-read.sh` to record which test ID each screenshot belongs to and have `verify-gate.sh` match on that ID.
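
A minimal sketch of that extension, assuming screenshots are named after their test ID (`feature-1.png` for `feature-1`). The naming convention, `SEEN_DIR`, both function names, and status 2 as "deny" are hypothetical; working out which test ID a given write changes is left to the caller.

```bash
# Hypothetical marker directory; real hooks would need a path that persists between calls
SEEN_DIR=$(mktemp -d)

# Hypothetical: record one marker per test ID (assumes <test-id>.png naming)
record_evidence() {
  case "$1" in
    *.png) touch "$SEEN_DIR/$(basename "$1" .png)" ;;
  esac
}

# Hypothetical: allow (0) or deny (2, assumed status) marking test ID $1 as passing
allow_pass() {
  local marker="$SEEN_DIR/$1"
  if [ -e "$marker" ]; then
    rm "$marker"   # one screenshot unlocks one write for this test only
    return 0
  fi
  echo "No evidence read for $1" >&2
  return 2
}

record_evidence shots/feature-1.png
allow_pass feature-2 || echo "feature-2: denied"
allow_pass feature-1 && echo "feature-1: allowed"
```

One marker file per test ID keeps the lookup to a single existence check, and evidence for one feature can no longer unlock another.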

For unattended multi-session runs, pair this config with the [`ralph-loop`](https://github.com/anthropics/claude-plugins-official/tree/main/plugins/ralph-loop) plugin or a wrapper script that calls `claude -p "continue from PROGRESS.md"` in a loop.
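
A minimal sketch of such a wrapper. The name `run_sessions`, the session cap, and stopping on the first failed session are assumptions, not part of this config:

```bash
# Hypothetical wrapper: run up to $1 sessions (assumed default: 10) from the project root
run_sessions() {
  local max="${1:-10}" i=0
  while [ "$i" -lt "$max" ]; do
    # Honor the kill switch between sessions too
    if [ -e AGENT_STOP ]; then
      echo "AGENT_STOP found; stopping after $i session(s)."
      return 0
    fi
    # Assumption: a non-zero exit should end the run instead of retrying
    if ! claude -p "continue from PROGRESS.md"; then
      echo "session failed; stopping." >&2
      return 1
    fi
    i=$((i + 1))
  done
  echo "Reached the cap of $max session(s)."
}
```

Call it as `run_sessions 20`. The `AGENT_STOP` check matters because the hook only halts tool calls; without it the loop would keep launching sessions that cannot do any work.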
